# swift-lsp

Swift language server (SourceKit-LSP) for Claude Code, providing code intelligence such as go-to-definition and diagnostics for Swift projects.

## Supported Extensions
`.swift`

## Installation

SourceKit-LSP is included with the Swift toolchain.

### macOS
Install Xcode from the App Store, or install Swift with Homebrew:
```bash
brew install swift
```
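
If you took the Xcode route, `xcrun` can report where the active toolchain keeps the server. A minimal sketch, assuming Xcode's command-line tools are set up; `find_xcode_lsp` is a hypothetical helper name, not part of this plugin:

```bash
# Hypothetical helper: print the path of sourcekit-lsp in the active Xcode toolchain.
find_xcode_lsp() {
  if command -v xcrun >/dev/null 2>&1; then
    xcrun --find sourcekit-lsp
  else
    echo "xcrun is not available" >&2
    return 1
  fi
}

# Print a hint instead of aborting when the lookup fails.
find_xcode_lsp || echo "sourcekit-lsp not found via xcrun"
```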

### Linux
Download and install Swift from [swift.org](https://www.swift.org/download/).
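
If you install from a tarball, you will likely need to add the toolchain's `usr/bin` directory to your `PATH` yourself. A minimal sketch, assuming the archive contents were extracted to `$HOME/swift-toolchain` (a hypothetical location, as is the `SWIFT_HOME` variable name):

```bash
# Assumption: the extracted toolchain lives here; adjust to your own location.
SWIFT_HOME="$HOME/swift-toolchain"

# Prepend the toolchain's binaries so they take precedence over other copies.
export PATH="$SWIFT_HOME/usr/bin:$PATH"
```

To keep the change across sessions, add these lines to your shell profile (for example, `~/.bashrc`).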

After installation on either platform, `sourcekit-lsp` should be available in your `PATH`.
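
One way to confirm this is to ask the shell to resolve the command name. A minimal sketch; `check_on_path` is a hypothetical helper, and it only checks that the command resolves, not that the server starts:

```bash
# Hypothetical helper: report whether a command name resolves in the current shell.
check_on_path() {
  local resolved
  if resolved="$(command -v "$1")"; then
    echo "found: $resolved"
  else
    echo "missing: $1"
  fi
}

check_on_path sourcekit-lsp
```

Run the check in the same shell you use to launch Claude Code, since child processes inherit that shell's `PATH`.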

## More Information
- [SourceKit-LSP GitHub](https://github.com/apple/sourcekit-lsp)
- [Swift.org](https://www.swift.org/)
